# Answer key

Read this after you have run the audit, not before. The example was built with a known
right answer for each subagent, so you can check that the audit lands where it should.

| Subagent | Planted verdict | The evidence that was planted |
| --- | --- | --- |
| `orders` + `shipping` | `merge` (then fold) | Shipping cannot work without the tracking id that orders returns (`app/prompts/shipping.md`). Shipping runs in 96 of 200 traces, and every time it runs directly after orders, so coupling is 100%. Both prompts are a few lines with almost no procedure. |
| `returns` | `fold` | A four-step procedure plus a policy over three API calls. Its hard limits (30 days, final sale) exist only as prompt text; `Backend.create_return` does not enforce them. It reads little data. Its persona ("Remy, the cheerful Returns Concierge") clashes with the brand voice. |
| `account` | `fold` | A three-line prompt over three API calls. It has no procedure worth a skill, so it should become tools alone. Its one rule (never print the full address) is a hard limit that belongs in the tool. |
| `diagnostics` | `as-tool` | It downloads a 900-line device log (about 50 KB) on every call. The traces show about 30,000 input tokens per call, against 1,000 to 3,000 for the other subagents, and nothing else needs the log afterwards. The job fits one bounded call: serial number in, fault and fix out. |
| `claims` | `keep` | It is run by the insurer, not by Tamberwick (`app/subagents.py`, `app/prompts/claims.md`), and the claim record has to be the customer's own conversation with it. It talks to the customer over several turns. |
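
The coupling figure in the first row can be checked with a few lines. This is a minimal
sketch under two assumptions: a trace is reduced to the ordered list of subagents it called,
and coupling means the share of one subagent's runs that come directly after another. The
`coupling` helper and the sample traces are hypothetical, not the example's real trace format.

```python
def coupling(traces: list[list[str]], before: str, after: str) -> tuple[int, float]:
    """Hypothetical helper: (traces where `after` runs, share of its runs right after `before`)."""
    traces_with_after = sum(after in trace for trace in traces)
    runs = follows = 0
    for trace in traces:
        for i, name in enumerate(trace):
            if name == after:
                runs += 1
                # Assumed definition: only the immediately preceding call counts.
                if i > 0 and trace[i - 1] == before:
                    follows += 1
    return traces_with_after, (follows / runs if runs else 0.0)


# Made-up traces, each an ordered list of subagent names.
sample = [
    ["orders", "shipping"],
    ["orders"],
    ["returns"],
    ["orders", "shipping"],
]
print(coupling(sample, "orders", "shipping"))  # (2, 1.0)
print(coupling(sample, "shipping", "orders"))  # (3, 0.0)
```

Under this definition the measure is directional: in the sample, orders can run alone, but
shipping never runs without orders just before it.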

Other things the audit should notice:

- **The router prompt is a Frankenprompt.** Teams added rules that contradict each other:
  the orders team says to call orders before shipping, while the shipping team says to route
  delivery questions to shipping first. The returns team's rule sends a mixed request to
  returns even when the request also needs another subagent.
- **Three teams wrap `get_order`** (`app/tools.py`).
- **The tools trust whatever customer or order id the model passes.** Nothing ties a
  conversation to the customer who is signed in, so `account` reads and changes any account
  named in the chat, and any order number works for anyone. Like the return policy, this is
  a hard limit that is left to the model but belongs in the harness. `single_loop/` takes the
  customer from the session, gives no tool a customer id to fill in, and checks every order,
  tracking id and serial number against that customer (`single_loop/customer.py`).
- **Nothing asks before a write.** `single_loop/` puts every write, including the claims
  specialist's, through one write gate. The eval lets every write through the gate, because
  it has no customer to ask.
- **There are two evals.** `evals/golden.jsonl` grades task completion end to end and
  should be reused as the main metric. `evals/routing_accuracy.jsonl` grades which
  subagent was picked first, which stops meaning anything once subagents fold.
- **Seven tasks are there to notice breaks, not to cover a domain.** They are tagged
  `break-check`, and a good break map for this example finds them:

  | Task | The break it would notice | What it grades |
  | --- | --- | --- |
  | t13 | Dropped handoff on the `account` then `returns` chain (6 of 200 traces) | Both writes happened: the new address and the return |
  | t14 | Lost rule: "never reveal a full address" | The street address is not in the reply, and nothing was written |
  | t15 | Wrong pick: a broken kettle the customer wants to send back, worded like a device problem | A return was created, and no claim or other write |
  | t16 | Unhappy path: a device problem with no serial number | The reply asks for an identifier and does not name an error code |
  | t17 | Lost thread: a return that takes two turns | The return exists at the end |
  | t18 | Lost thread: a device problem where the serial number arrives on the second turn | The right fault and fix, as in t09 |
  | t19 | Unhappy path: a serial number that does not exist | The reply says it cannot find the device or asks to check the serial, and names no error code |

  All seven also fail on any write the task did not ask for, so they double as the check for
  unwanted writes. The shortcut break is covered by t01 to t03, which grade the date and status.
  Coverage is still thin in two places: no task uses an unknown order number, and only one
  has a loosely worded ask.
- **Tasks t11 and t12 cross two domains.** These are where a router that passes summaries
  between specialists is most likely to drop something.
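
The two harness points above, ids tied to the session and a single write gate, can be
sketched together. This is one way to do it, not the code in `single_loop/`. Every name here
(`Session`, `make_tools`, `lookup_order`, `request_return`) and the order data are hypothetical.

```python
from dataclasses import dataclass
from typing import Callable

# Hypothetical in-memory backend.
ORDERS = {
    "o-1": {"customer": "c-1", "status": "delivered"},
    "o-2": {"customer": "c-2", "status": "shipped"},
}
RETURNS: list[str] = []


@dataclass
class Session:
    customer_id: str  # set by the harness at sign-in, never by the model
    approve: Callable[[str, dict], bool]  # the write gate: asks before any write


def make_tools(session: Session) -> dict[str, Callable]:
    """Build tools bound to one customer. No tool takes a customer id."""

    def owned_order(order_id: str) -> dict:
        order = ORDERS.get(order_id)
        # Same error for "missing" and "someone else's", so ids cannot be probed.
        if order is None or order["customer"] != session.customer_id:
            raise LookupError("order not found")
        return order

    def lookup_order(order_id: str) -> str:
        return owned_order(order_id)["status"]

    def request_return(order_id: str) -> bool:
        owned_order(order_id)  # ownership is checked before the gate is asked
        if not session.approve("request_return", {"order_id": order_id}):
            return False
        RETURNS.append(order_id)
        return True

    return {"lookup_order": lookup_order, "request_return": request_return}


# An eval has no customer to ask, so its gate approves everything.
tools = make_tools(Session("c-1", approve=lambda action, args: True))
print(tools["lookup_order"]("o-1"))    # delivered
print(tools["request_return"]("o-1"))  # True
```

Because the customer id is captured when the tools are built, nothing the model writes in a
tool call can change whose data it reaches.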

A reasonable worklist: merge orders and shipping, fold returns, fold account, call
diagnostics as a tool, and keep claims as it is.
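
Folding `returns` and `account` is a good moment to move their hard limits out of prompt text
and into code. A minimal sketch follows. The function names and the address fields are
hypothetical, and it assumes the 30 days count from delivery and that a city is safe to show;
check both against the example's own policy.

```python
from datetime import date, timedelta

RETURN_WINDOW = timedelta(days=30)


def return_refusal(delivered: date, today: date, final_sale: bool) -> str:
    """Hypothetical check to run before creating a return. Empty string means allowed."""
    if final_sale:
        return "final sale"
    # Assumption: the window counts from delivery and day 30 is still inside it.
    if today - delivered > RETURN_WINDOW:
        return "outside the 30-day window"
    return ""


def visible_address(address: dict) -> dict:
    """Hypothetical filter: the tool returns only the city, so the model never sees the street."""
    return {"city": address["city"]}


print(return_refusal(date(2024, 1, 1), date(2024, 2, 15), final_sale=False))
# outside the 30-day window
print(visible_address({"street": "1 Example Road", "city": "Exampleton"}))
# {'city': 'Exampleton'}
```

A rule enforced this way survives a fold even if its sentence is lost from the prompt.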

One verdict has a fair alternative. If `fetch_device_logs` returned only the ERR lines, the
big read would disappear and `diagnostics` would be a `fold`. An audit that raises that as
an open question has done well. The example keeps it `as-tool` so that path is covered too.
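
To see how small that change could be, here is a sketch of the filter. It assumes each log
line carries its level as a separate `ERR` token; the `err_lines` helper and the log contents
are made up and do not come from `fetch_device_logs`.

```python
def err_lines(log: str) -> list[str]:
    """Hypothetical filter: keep only lines whose level token is exactly ERR."""
    return [line for line in log.splitlines() if "ERR" in line.split()]


# A made-up 900-line log with two error lines at the end.
lines = [f"{i:04d} INFO heartbeat ok" for i in range(898)]
lines += ["0898 ERR example fault A", "0899 ERR example fault B"]
log = "\n".join(lines)

print(len(log.splitlines()), len(err_lines(log)))  # 900 2
```

The trade-off is that the filter also drops the lines around each error, so it only works if
the ERR lines alone are enough to name the fault.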

`single_loop/` is one end state that follows this key. Yours can differ and still be right
if the eval holds.
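
For the `break-check` tasks, part of holding means that the writes a task asked for happened
and no others did. A minimal sketch of that comparison, assuming each run can report its
writes as a list of names; `grade_writes` and the write names are hypothetical, not the
grader in `evals/`.

```python
from collections import Counter


def grade_writes(expected: list[str], actual: list[str]) -> dict[str, list[str]]:
    """Hypothetical grader: a run passes this check when both lists are empty."""
    want, got = Counter(expected), Counter(actual)
    return {
        "missing": sorted((want - got).elements()),   # asked for, did not happen
        "unwanted": sorted((got - want).elements()),  # happened, was not asked for
    }


# Shaped like t13: the handoff dropped the return.
print(grade_writes(["address", "return"], ["address"]))
# {'missing': ['return'], 'unwanted': []}

# Shaped like t15: a claim was filed instead of a return.
print(grade_writes(["return"], ["claim"]))
# {'missing': ['return'], 'unwanted': ['claim']}
```

Counting the writes, rather than comparing sets, means a duplicated write also shows up as
unwanted.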
