# Example: Tamberwick Home support desk

A small, runnable multi-agent system to try the kit on. Everything about Tamberwick Home is
made up.

| Path | What it is |
| --- | --- |
| `app/` | The system as it starts: a router plus six subagents, each with its own prompt, tools and context |
| `evals/golden.jsonl` | Nineteen end-to-end tasks, graded on what the agent did and what it told the customer. t01 to t12 cover each domain. t13 to t19, tagged `break-check`, are there to catch a change that breaks something. Each task names the signed-in customer in its `customer` field |
| `evals/routing_accuracy.jsonl` | An older eval that only checks which subagent was picked |
| `evals/run_eval.py` | The eval runner. `--help` shows the options |
| `traces/traces.jsonl` | 200 synthetic production traces, one line per subagent call |
| `single_loop/` | One end state: the same agent as a single loop |
| `RUNBOOK.md` | How to run the kit on this example |
| `ANSWER-KEY.md` | The verdict each subagent was built to deserve. Read it after the audit |
| `example-run/` | Two real runs of the runbook, each with its plan, results, traces and diff: one for a fold, and one in `as-tool/` for a subagent called as a tool. Read it after the audit |

The backend in `app/backend.py` is in memory and deterministic, so every run sees the same
orders, shipments and device logs.
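
One common way to get that property is to build each run's state from a fresh copy of fixed
seed data. A minimal sketch, assuming that approach: the `Backend` class, `cancel_order` and
the records are hypothetical and are not taken from `app/backend.py`.

```python
import copy

# Hypothetical seed data: fixed values, no clock and no random source.
SEED = {
    "orders": {"o-1": {"status": "processing"}},
    "shipments": {"s-1": {"order": "o-1", "status": "label_created"}},
    "device_logs": {"d-1": ["boot ok", "wifi lost"]},
}


class Backend:
    """Hypothetical in-memory backend."""

    def __init__(self) -> None:
        # A deep copy keeps writes in one instance away from SEED and other instances.
        self.data = copy.deepcopy(SEED)

    def cancel_order(self, order_id: str) -> None:
        self.data["orders"][order_id]["status"] = "cancelled"


first = Backend()
first.cancel_order("o-1")
second = Backend()
print(second.data["orders"]["o-1"]["status"])  # prints "processing"
```

With the data fixed, a difference between two eval runs points at the agent rather than at
the backend.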

`app/` is the "before" system. Its gaps are left in so the audit has something to find, so do
not copy it as a starting point.
