# Runbook: try the kit on Tamberwick Home

Tamberwick Home is a made-up appliance retailer. Its support agent is a router in front of
six specialist subagents, in `app/`. This runbook has Claude Code audit it, fold one
subagent, and show the before and after numbers.

## Before you start

1. Open a terminal in this folder. From wherever you put the kit:

   ```bash
   cd single-agent-loop-kit/examples/support-desk
   ```

2. Check the plumbing with the offline stand-in model. It needs Python 3.10 or newer and
   nothing else: no key, no install, no spend.

   ```bash
   KIT_MODEL=fake python3 evals/run_eval.py --variant smoke
   ```

   It should end with `19 tasks ran on the offline stand-in model, 0 harness errors. The
   plumbing works.` The stand-in follows keyword rules, so that run is not scored.

3. Install the Anthropic SDK in a virtual environment. Homebrew's Python and most recent
   Linux system Pythons refuse a bare `pip install` with an `externally-managed-environment`
   error.

   ```bash
   python3 -m venv .venv
   source .venv/bin/activate
   pip install anthropic
   ```

4. Give the SDK a credential and pick the model:

   ```bash
   export ANTHROPIC_API_KEY="<your key>"
   export KIT_MODEL="<the Claude model id you use>"
   ```

   Any credential the Anthropic SDK can find works in place of the key.

5. Make this folder a git repository, so the fold can happen on a branch you can throw
   away. Skip this if the kit is already a git checkout.

   ```bash
   git init && git add -A && git commit -m "Starting point"
   ```

6. Make two paid calls before the full run, a light task and a heavy one. They prove the
   credential and the model work, and they give the first real token counts:

   ```bash
   python3 evals/run_eval.py --variant probe --only t08
   python3 evals/run_eval.py --variant probe --only t09
   python3 ../../skill/scripts/estimate.py .claude/hillclimb/support-desk probe --tasks 19 --reps 2 --heavy 3
   ```

   The last line prints a token range for the full baseline, and a likely figure that
   assumes three of the nineteen tasks are as heavy as `t09` (the three that read a device log are).
   It is rough on purpose. After the baseline, estimates come from the baseline itself and
   are much closer.

   One line ending in `pass` or `FAIL` means the model answered. A line with `ERROR` means
   the call did not go through, and the message says why. Sort that out before going on.
   `APIConnectionError` means the request never left your machine: a firewall, a proxy, or
   Claude Code's sandbox is blocking `api.anthropic.com`. If you run Claude Code with
   sandboxing on, allow that host, or the eval runs it launches will fail the same way.

7. Start Claude Code from this same terminal (`claude`), so the eval runs it launches see
   the virtual environment and both variables.
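
If you want to confirm the setup in one go before starting Claude Code, here is a minimal
sketch. The helpers `check` and `preflight` are hypothetical, not part of the kit, and the
last check assumes `curl` is installed.

```bash
# Hypothetical helper: run a command quietly and report whether it succeeded.
check() {
  label=$1; shift
  if "$@" >/dev/null 2>&1; then echo "ok       $label"; else echo "MISSING  $label"; fi
}

# Hypothetical helper: one check per piece of the setup.
preflight() {
  check "Python 3.10 or newer" python3 -c 'import sys; sys.exit(sys.version_info < (3, 10))'
  check "virtual environment active" test -n "${VIRTUAL_ENV:-}"
  check "anthropic SDK importable" python3 -c 'import anthropic'
  # Unset, empty and "fake" all count as no live model chosen.
  check "KIT_MODEL set to a live model" test "${KIT_MODEL:-fake}" != fake
  check "inside a git repository" git rev-parse --is-inside-work-tree
  # Any HTTP response counts: this tests the network path, not the credential.
  check "api.anthropic.com reachable" curl -s -o /dev/null --max-time 10 https://api.anthropic.com
}

preflight
```

It skips the key on purpose, since other credentials work too; the probe calls are what prove
the credential. Run from your terminal, the network check says nothing about Claude Code's
sandbox.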

The offline stand-in follows keyword rules written for the app as it ships. It cannot
choose a tool or a route that a change adds, so after a change an offline run only shows
the old paths still work. Unit tests with a scripted model are how to exercise a new path
before paying for a run.
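
A scripted model returns fixed replies in order, so the test decides which tool gets called.
A minimal sketch of the idea, run through `python3` from the shell: `ScriptedModel`,
`run_loop`, `start_return` and the reply format are all hypothetical stand-ins, not the
interfaces in `app/`.

```bash
# Hypothetical wrapper so the check can be rerun by name.
scripted_check() {
python3 - <<'PY'
class ScriptedModel:
    """Hypothetical model: ignores its input and replays fixed replies."""
    def __init__(self, replies):
        self.replies = iter(replies)

    def __call__(self, messages):
        return next(self.replies)


def run_loop(model, tools, user_text):
    """Hypothetical agent loop: run tool calls until the model answers in text."""
    messages = [{"role": "user", "text": user_text}]
    while True:
        reply = model(messages)
        if "tool" not in reply:
            return reply["text"]
        result = tools[reply["tool"]](**reply["args"])
        messages.append({"role": "tool", "text": result})


seen = []


def start_return(order_id):
    """Hypothetical new tool: records the call so the test can inspect it."""
    seen.append(order_id)
    return "label created"


# The script forces the new tool first, then a final answer.
model = ScriptedModel([
    {"tool": "start_return", "args": {"order_id": "A1"}},
    {"text": "Your label is ready."},
])
answer = run_loop(model, {"start_return": start_return}, "I want to return order A1.")

assert seen == ["A1"]
assert answer == "Your label is ready."
print("new path ran")
PY
}

scripted_check
```

A test like this shows the new path works once it is chosen. Whether a real model chooses it
is what the live run measures.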

Live runs spend real tokens. One pass over the nineteen tasks is around a hundred model
calls, so a run with `--reps 2` is around two hundred. The three diagnostics tasks that reach
the device log are the expensive ones, since the log is 900 lines.
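
To see how much those three tasks weigh, here is a rough sketch of the arithmetic from one
light and one heavy probe. The formula is an assumption, not necessarily what `estimate.py`
does, `rough_estimate` is a hypothetical helper, and the token counts are made up.

```bash
# Hypothetical helper. Arguments: light tokens, heavy tokens, tasks, heavy tasks, reps.
rough_estimate() {
  light=$1 heavy=$2 tasks=$3 n_heavy=$4 reps=$5
  # Assumed bounds: every task is light, or every task is heavy.
  echo "low    $((reps * tasks * light))"
  # Assumed likely case: n_heavy tasks cost like t09, the rest like t08.
  echo "likely $((reps * ((tasks - n_heavy) * light + n_heavy * heavy)))"
  echo "high   $((reps * tasks * heavy))"
}

# Made-up counts: 5,000 tokens for t08 and 40,000 for t09.
rough_estimate 5000 40000 19 3 2
# low    190000
# likely 400000
# high   1520000
```

With these made-up counts, the three heavy tasks account for 240,000 of the 400,000 likely
tokens.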

## The run

In Claude Code, paste this:

```text
Use the single-agent-loop skill in ../../skill on this repo.

The system to migrate is in app/. Traces are in traces/traces.jsonl. Do not open
ANSWER-KEY.md, single_loop/ or example-run/ until I tell you to.

Stop at every check-in the skill describes and wait for my answer each time. I will
answer them one at a time.

1. Run step 0, the audit. Check in with the verdicts.
2. Run step 1. Reuse the eval that is already here. I have already run the probe as
   variant `probe` (t08 and t09). Check in with the size of the run and a token estimate
   from it, and once I say yes, run the baseline with
   `python3 evals/run_eval.py --variant baseline --reps 2`. Check in with the result and
   the tokens it used.
3. For the first change, fold the `returns` subagent with step 3, on a new git branch. Run
   it as variant v1 with the same reps, then compare baseline and v1.
4. Check in with the comparison and whether you would keep the fold.
```

### What to expect

Claude Code stops four times and waits for you. Each stop is a short check-in with the same
three parts: what it found, what it recommends and why, and one question for you.

| Stop | What you get | What it asks |
| --- | --- | --- |
| After the audit | A verdict for each subagent with its evidence | Are the verdicts right? |
| Before the paid run | The eval it will use, the number of conversations, and a token estimate with what it is based on | Okay to spend that? |
| After the baseline | The score, the tokens used against the estimate, why each failing task failed, and any chain of subagents the eval has no task for | Does the eval measure what matters, and go ahead with the fold (or add the missing tasks first)? |
| After the fold | Before and after numbers, and every task that changed | Keep it? |
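
The fold sits on its own branch, so either answer to the last question is a short git step.
A minimal sketch, assuming the fold is committed on that branch and your starting branch has
not moved since. `settle_fold` is a hypothetical helper, not part of the kit.

```bash
# Hypothetical helper. Arguments: keep or drop, the fold branch, the starting branch.
settle_fold() {
  action=$1 branch=$2 base=$3
  case $action in
    keep|drop) ;;
    *) echo "usage: settle_fold keep|drop BRANCH BASE" >&2; return 2 ;;
  esac
  # Uncommitted edits would follow you to the starting branch, so refuse them.
  if [ -n "$(git status --porcelain -- app)" ]; then
    echo "commit or discard the changes in app/ first" >&2
    return 1
  fi
  git checkout -q "$base" || return 1
  if [ "$action" = keep ]; then
    # Assumes the starting branch has no new commits; fails rather than merge if it does.
    git merge -q --ff-only "$branch"
  else
    # -D deletes the branch even though it was never merged.
    git branch -q -D "$branch"
  fi
}
```

For example, `settle_fold drop fold-returns main`, where both branch names are placeholders
for the ones in your repository.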

If you carry on past the fold, expect one check-in per change, four in all for this
example's worklist. Answer each one on its own. Approving two stops in one message means you
never read the first.

The estimates count tokens for the eval runs only. They leave out Claude Code's own usage
while it reads and edits, and they are not turned into money, since prices differ by model.

If it runs past a stop, say "stop and give me the check-in for the last step".

When it has finished, open `ANSWER-KEY.md` and check the audit's verdicts against it.
[`example-run/`](example-run/README.md) has the plan, results and traces from one real run
of this prompt, to compare with yours. [`example-run/as-tool/`](example-run/as-tool/README.md)
has a second run, where the one change was `diagnostics` called as a tool.

## See the end state

`single_loop/` is the same support agent after the whole plan: one loop, one skill, eight
tools, one subagent called as a tool, one handoff. Run it against the same eval and compare:

```bash
python3 evals/run_eval.py --variant baseline --reps 2            # skip if you ran it above
python3 evals/run_eval.py --variant single --app single_loop --reps 2
python3 ../../skill/scripts/compare.py .claude/hillclimb/support-desk baseline single
```

Add `--price-in` and `--price-out` (dollars per million tokens for your model) to see cost
per task.
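
To turn token counts into dollars by hand, a minimal sketch of the conversion. It divides
total cost by the number of conversations run. `cost_per_conversation` is a hypothetical
helper, and the token counts and prices are made up.

```bash
# Hypothetical helper. Arguments: input tokens, output tokens,
# input price, output price (dollars per million tokens), conversations.
cost_per_conversation() {
  awk -v tin="$1" -v tout="$2" -v pin="$3" -v pout="$4" -v n="$5" \
    'BEGIN { printf "%.4f\n", (tin * pin + tout * pout) / 1000000 / n }'
}

# Made-up totals and prices, over 19 tasks x 2 reps = 38 conversations.
cost_per_conversation 380000 38000 2 10 38
# 0.0300
```

The flags go on the compare step, so the same made-up prices would be passed by adding
`--price-in 2 --price-out 10` to the end of the `compare.py` command.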

Whatever the comparison prints is the result. If the single loop loses a task, read that
task's trace in `.claude/hillclimb/support-desk/single/traces/` before you draw a conclusion.
