# Example run: baseline and the first fold

This is a real run of the runbook on this example, kept so you can see what the kit's output
looks like before you spend anything. Read it after your own audit, not before, because the
plan it contains gives away the verdicts.

The run was made on 2026-10-08 with `KIT_MODEL=claude-opus-5`, two reps per variant and no
harness errors. It is scored on the twelve tasks the eval had then, t01 to t12. The eval has
nineteen tasks now: t13 to t19 were added afterwards and were not part of this run. Claude
Code did the work from the runbook prompt without seeing `ANSWER-KEY.md` or `single_loop/`.

Two edits were made after the run. First, the made-up retailer had a different name at the
time, and it was swapped for Tamberwick Home throughout, including inside the results, traces
and diff. Second, the measured results and the findings drawn from them were removed from this
write-up and from `plan/PLAN.md`. Nothing else in the records was changed, and nothing was
rerun. The command under "The comparison" prints the results from the recorded logs.

| Path | What it is |
| --- | --- |
| `plan/PLAN.md` | The plan the audit wrote: a verdict per subagent, the eval and the worklist |
| `plan/inventory.tsv` | One row per subagent with the evidence behind its verdict |
| `results/baseline/` | 24 graded rows and 24 traces for the system as it started |
| `results/v1/` | The same for the returns fold, plus `change.md`, the one-line note of what changed |
| `fold-returns.diff` | The code change behind v1 |
| `as-tool/` | A second run, a day later on seventeen tasks: a fresh baseline and `diagnostics` called as a tool. It has its own `README.md` |
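
The row counts follow from the run's shape, and so does the weight of a single result. A rough
sketch follows. The symbols $T$ (tasks) and $R$ (reps) are introduced here for illustration:

$$
\text{rows} = T R, \qquad
\Delta_{\text{task}} = \frac{1}{R}
$$

With $T = 12$ and $R = 2$ that gives 24 rows per variant, and one flipped row would move its
task by $1/2$. With $R = 3$ that step shrinks to $1/3$.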

## The comparison

From `examples/support-desk`:

```bash
python3 ../../skill/scripts/compare.py example-run/results baseline v1
```
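
To set a newer run against the recorded baseline, both variants need to be visible to
`compare.py` at once. A minimal sketch, assuming `compare.py` treats each subdirectory of the
results path as one variant and accepts `--skip-tag` after its positional arguments. The
helper `compare_with_recorded` and the variant name `new` are hypothetical, not part of the kit.

```bash
# Hypothetical helper. Run it from examples/support-desk.
# Usage: compare_with_recorded NEW_RUN_DIR
compare_with_recorded() {
  local new_run=$1 work rc
  work=$(mktemp -d) || return 1

  # Copy both variants into a scratch directory so the recorded logs stay untouched.
  # Assumption: each subdirectory of the results path is read as one variant.
  cp -R example-run/results/baseline "$work/baseline" &&
    cp -R "$new_run" "$work/new" &&
    python3 ../../skill/scripts/compare.py "$work" baseline new --skip-tag break-check
  rc=$?

  # Remove the scratch copy and pass on the exit code of the last step that ran.
  rm -rf "$work"
  return "$rc"
}
```

Call it with the directory that holds your own variant, for example
`compare_with_recorded path/to/your/variant`. The `--skip-tag break-check` flag keeps the
comparison on the twelve tasks this run was scored on.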

## What this run does not show

- **Two reps is thin.** One flipped result moves a task's score by half. Use three or more
  reps when a decision rests on a single task.
- **Only one change was made.** The other items on the worklist and `single_loop/` were not
  run. The as-tool change was run later, on its own, and is in `as-tool/`. The audit's
  verdict for `orders` and `shipping` is a merge, which the plan's worklist carries out as
  one fold of the pair straight into the main agent. The plan's default order puts that fold
  ahead of the returns fold, but the runbook asks for returns first because it is the
  smallest change to watch.
- **The eval never tried a return the policy forbids.** The refusal now built into
  `create_return` is proven by the unit test in the diff, not by this run.
- **One chain was not covered.** Production traces include `account` then `returns`, and the
  eval had no task for it. The kit did not check for that when this run was made. It does
  now (`chain_coverage.py`), and t13 was added for it afterwards, along with six more tasks
  that watch for other breaks. To compare a newer run with this one on the same twelve
  tasks, add `--skip-tag break-check` to `compare.py`.
- **The with-and-without-skill check was not finished**, so there is no evidence here on
  whether the returns skill earns its place.
- **The kit has changed since.** The run used the kit as it was on 2026-10-08. The runner now
  also writes a `run.json` beside the results, and `compare.py` prints more. The app part
  of `fold-returns.diff` still applies to the current example. Its test hunk does not,
  because `tests/test_kit.py` has moved on.
