# Example run: a fresh baseline and `diagnostics` called as a tool

A second real run of this example, kept beside the first one. Read it after your own audit,
not before: the plan in here gives away the verdicts.

Run on 2026-10-09 with `KIT_MODEL=claude-opus-5` and no harness errors. The baseline and v1
(the system with the change applied) each have two reps of every task. The two rerun variants
each have four reps of two tasks. The eval had seventeen tasks then, t01 to t17, and the run
is scored on those seventeen. It has nineteen now: t18 and t19 came out of this run's own
check-in and have not been run on a real model.

Claude Code did the work from the runbook prompt with one difference: the person asked for a
single change, `diagnostics` called as a tool (step 4), instead of the returns fold. Claude
Code did not see `ANSWER-KEY.md`, `single_loop/` or the first example run.

One edit was made after the run: the measured results and the findings drawn from them
were removed from this write-up and from `plan/PLAN.md`. The results, traces, `run.json`
files and diff are as the run left them, and the commands under "The comparison" print the
results from those files. On 2026-10-09 all 84 scored rows were regraded from their traces
with the grader as it stood that day, which is stricter about extra writes than the one the
run used. Every grade came out the same.
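
A minimal sketch of where the 84 comes from and what a regrade checks. The task and rep
counts are the ones above. The row fields, `changed_grades`, `strict_grade` and the two
sample rows are hypothetical, not the kit's grader or data.

```python
from typing import Callable

# Scored rows per results directory: tasks x reps.
ROW_COUNTS = {
    "baseline": 17 * 2,
    "v1": 17 * 2,
    "baseline-t01-t10": 2 * 4,
    "v1-t01-t10": 2 * 4,
}


def changed_grades(rows: list[dict], grade: Callable[[dict], bool]) -> list[str]:
    """Return the id of every row whose stored grade differs from a fresh one."""
    # Assumed row shape: {"id": str, "passed": bool, "trace": dict}.
    return [row["id"] for row in rows if grade(row["trace"]) != row["passed"]]


def strict_grade(trace: dict) -> bool:
    """Hypothetical grader: pass only if the writes are exactly the expected ones."""
    return sorted(trace["writes"]) == sorted(trace["expected_writes"])


# Made-up rows. Row "b" was stored as a pass but made one extra write.
sample = [
    {"id": "a", "passed": True,
     "trace": {"writes": ["ticket"], "expected_writes": ["ticket"]}},
    {"id": "b", "passed": True,
     "trace": {"writes": ["ticket", "refund"], "expected_writes": ["ticket"]}},
]

print(sum(ROW_COUNTS.values()))              # 84
print(changed_grades(sample, strict_grade))  # ['b']
```

In these terms, "every grade came out the same" means the list of changed rows was empty.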

| Path | What it is |
| --- | --- |
| `plan/PLAN.md` | The plan the session wrote: verdicts, the eval and its gaps, the break map, the baseline run, and the one change under "Item 4" |
| `plan/inventory.tsv` | One row per subagent with the evidence behind its verdict |
| `results/probe/` | The two conversations run before the baseline, on which the first token estimate rests |
| `results/baseline/` | 34 graded rows and 34 traces for the system as it started, and `run.json`, the record of how the run was made |
| `results/v1/` | The same for `diagnostics` as a tool, plus `change.md` |
| `results/baseline-t01-t10/`, `results/v1-t01-t10/` | Four more reps of two tasks on each side, run before the decision |
| `as-tool-diagnostics.diff` | The code change behind v1. It applies to the example as it is now |

## The comparison

From `examples/support-desk`:

```bash
python3 ../../skill/scripts/compare.py example-run/as-tool/results baseline v1
python3 ../../skill/scripts/compare.py example-run/as-tool/results baseline-t01-t10 v1-t01-t10
```

The first compares the two full runs. The second compares the four extra reps of t01 and
t10 described below.
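
As a rough picture of a per-task comparison between two variants, here is a minimal sketch.
It is not `compare.py`. The row fields, both function names and the sample rows are
hypothetical, and the task names are made up so they cannot be read as results.

```python
from collections import defaultdict


def pass_counts(rows: list[dict]) -> dict[str, tuple[int, int]]:
    """Map each task to (passes, reps)."""
    # Assumed row shape: {"task": str, "passed": bool}, one row per rep.
    counts = defaultdict(lambda: [0, 0])
    for row in rows:
        counts[row["task"]][0] += int(row["passed"])
        counts[row["task"]][1] += 1
    return {task: (passes, reps) for task, (passes, reps) in counts.items()}


def side_by_side(before: list[dict], after: list[dict]) -> dict:
    """Pair the counts for every task that both variants ran."""
    a, b = pass_counts(before), pass_counts(after)
    return {task: (a[task], b[task]) for task in sorted(a.keys() & b.keys())}


# Made-up rows: two tasks, two reps each.
before = [{"task": "tA", "passed": True}, {"task": "tA", "passed": True},
          {"task": "tB", "passed": False}, {"task": "tB", "passed": True}]
after = [{"task": "tA", "passed": True}, {"task": "tA", "passed": False},
         {"task": "tB", "passed": True}, {"task": "tB", "passed": True}]

for task, ((p0, n0), (p1, n1)) in side_by_side(before, after).items():
    print(f"{task}: {p0}/{n0} -> {p1}/{n1}")
# tA: 2/2 -> 1/2
# tB: 1/2 -> 2/2
```

The sketch keeps counts rather than percentages so the number of reps stays visible. Both
made-up variants pass 3 of 4 overall, and only the per-task view shows that they differ.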

## What happened next

The check-in after the change did not settle on keep, fix or revert. It proposed four more
reps of t01 and t10 on both variants, 16 conversations in all, as the way to decide, and
the person chose that. (`plan/PLAN.md` records the reruns as asked for by the person.)
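
A small sketch of the size of that rerun and roughly what it buys. The counts come from the
text. The Wilson score interval is swapped in here for illustration, and nothing says the
session or `compare.py` used it. It assumes reps are independent, and the all-pass case is
hypothetical, not a result from this run.

```python
from math import sqrt

TASKS, VARIANTS = 2, 2          # t01 and t10, on baseline and v1
FIRST_REPS, EXTRA_REPS = 2, 4

conversations = TASKS * VARIANTS * EXTRA_REPS  # 16
reps_per_task = FIRST_REPS + EXTRA_REPS        # 6 on each variant


def wilson(passes: int, reps: int, z: float = 1.96) -> tuple[float, float]:
    """Approximate 95% Wilson score interval for a pass rate (illustrative choice)."""
    p = passes / reps
    denom = 1 + z * z / reps
    centre = (p + z * z / (2 * reps)) / denom
    half = z * sqrt(p * (1 - p) / reps + z * z / (4 * reps * reps)) / denom
    # Clamp so floating-point error cannot push a bound outside [0, 1].
    return max(0.0, centre - half), min(1.0, centre + half)


# Hypothetical best case: every rep passes.
for n in (FIRST_REPS, reps_per_task):
    low, _ = wilson(n, n)
    print(f"{n}/{n} passes: lower bound {low:.2f}")
# 2/2 passes: lower bound 0.34
# 6/6 passes: lower bound 0.61
```

Under those assumptions, even a clean six out of six leaves a wide range for the true pass
rate.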

The person kept the change. It stays on its branch, and the worklist's other three items
were not started.

## What this run does not show

- **Two reps were too few to decide on.** The decision took 16 more conversations, and six
  reps per task on each variant is still a small number.
- **Only one change was made, out of worklist order.** The as-tool change came before any
  fold, so the router was still a router. Its prompt forbids answering the customer, and
  the session added one sentence so the router could ask for a serial number.
- **The old route was already out of the router's sight when v1 was scored.** `diagnostics`
  left the `delegate` list and the router's prompt in the same change. The dispatch code is
  still on the branch and would still run `diagnostics` if asked, so the only thing keeping
  the old route closed is the list the router is shown. The person chose to leave the
  branch exactly as it was scored.
- **Two gaps were known and left open.** At the check-in after the baseline, the session
  found no task where the serial number arrives on a second turn and none for a serial
  number that does not exist. The person went ahead without them. They are t18 and t19 now.
- **The main agent could not check the conclusion against data.** Step 4 asks for that. The
  router has no data tools, so it had only the evidence list inside the result.
- **The offline stand-in could not reach the new tool.** Its router rules only know
  `delegate`, so with the diff applied an offline run still sends the device tasks down
  the old route. The new path was covered offline by the five unit tests in the diff and
  first met a model in the paid run.
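
The two points above about the old route share a cause, which a minimal sketch can show: the
list the router sees and the table the dispatch code runs from are separate. Apart from the
names `delegate` and `diagnostics`, everything here is hypothetical, including the `returns`
entry and the `enforce` switch, and none of it is the code in the diff.

```python
# Hypothetical dispatch table: still holds the old route.
DISPATCH = {
    "diagnostics": lambda task: f"diagnostics subagent ran: {task}",
    "returns": lambda task: f"returns subagent ran: {task}",
}

# Hypothetical list shown to the router: `diagnostics` has been taken out.
SHOWN_TO_ROUTER = ["returns"]


def delegate(name: str, task: str, enforce: bool = False) -> str:
    """Run a subagent. Without `enforce`, the shown list is never consulted."""
    if enforce and name not in SHOWN_TO_ROUTER:
        raise ValueError(f"{name} is not offered to the router")
    return DISPATCH[name](task)


def offline_stand_in(task: str) -> str:
    """Hypothetical fixed rule: it names a subagent without reading the shown list."""
    name = "diagnostics" if "device" in task else "returns"
    return delegate(name, task)


print(offline_stand_in("device will not start"))
# diagnostics subagent ran: device will not start
```

A caller that picks from the shown list never names `diagnostics`, but a rule that names it
directly still gets through. Checking the list inside the dispatch, as `enforce=True` does
here, would be one way to close the route.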
