# Single loop plan

Audit date: 2026-10-09
Repo and commit: examples/support-desk at 0610370 ("Starting point")

Edited after the run: the measured results, the token estimates and the result lines were
removed from this plan. `../README.md` has the commands that print the results from the
recorded logs.

## Status

- [x] Verdicts agreed with the person (end of step 0). Agreed 2026-10-09, including `diagnostics` as `as-tool` with the log-filter question still open.
- [x] Main eval agreed and baseline measured (end of step 1). Agreed 2026-10-09: `evals/golden.jsonl` as it stands, without the two gap tasks.

A new session picks up at the first unticked box here, then at the first unticked item in
the worklist.

## Verdicts

Traffic and token numbers are from `traces/traces.jsonl` (200 traces, 322 subagent calls,
2026-09-01 to 2026-09-02) through `coupling_map.py`. The backing record is
`single-loop/inventory.tsv`.

| Agent | Verdict | Why, in one sentence | Evidence | Confidence |
| --- | --- | --- | --- | --- |
| router | `main` | It routes every request and already writes the final reply, so it is what becomes the single loop. | `app/orchestrator.py:65-92`; `router.md:25` | high |
| orders | `merge:shipping` | Shipping never runs without it, and its only job in that chain is to hand over a tracking id. | shipping follows orders in 96 of 96 traces with shipping (48% of all traces); `orders.md:3-5` | high |
| shipping | `merge:orders` | It cannot start without the orders result and reads under a thousand tokens. | `shipping.md:3-4`; `router.md:17`; ~760 input tokens per call | high |
| returns | `fold` | A four-step procedure over three API calls with nothing that needs its own context. | `returns.md:4-8`; ~2,700 input tokens per call; 25% of traces | high |
| account | `fold` | Two sentences of prompt over three API calls. | `account.md:3-4`; ~1,060 input tokens per call; 15% of traces | high |
| diagnostics | `as-tool` | It reads a 900-line device log that the main agent has no use for in full, and hands back five sentences. | ~31,200 median input tokens per call (range 26k to 36k), 31% of subagent time at 12% of traces; `backend.py:90-106,183-186`; `diagnostics.md:5` | medium |
| claims | `keep` | The insurer runs it, and requires the claim record to be the customer's own conversation with its agent. | `app/subagents.py:67-70`; `claims.md:1-3`; multi-turn handoff at `orchestrator.py:54-58,86-91` | high |
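
The merge verdict rests on a count like "96 of 96 traces with shipping". A minimal sketch of
that count, assuming each trace reduces to an ordered list of agent names. The function
`follows` and the four sample traces are made up for illustration and are not taken from
`coupling_map.py`.

```python
def follows(traces, first, second):
    """Return (traces where `second` runs after `first`, traces that contain `second`)."""
    with_second = [chain for chain in traces if second in chain]
    # Count a trace only if `first` appears before the first call to `second`.
    after_first = [chain for chain in with_second if first in chain[: chain.index(second)]]
    return len(after_first), len(with_second)


# Hypothetical traces; the real ones are in traces/traces.jsonl.
traces = [
    ["orders", "shipping"],
    ["diagnostics", "orders", "shipping"],
    ["orders"],
    ["account", "returns"],
]
after, total = follows(traces, "orders", "shipping")
print(f"{after} of {total}, {total / len(traces):.0%} of all traces")  # 2 of 2, 50% of all traces
```

When the two numbers match, the second agent never ran without the first in the window measured.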

Why diagnostics is medium: the context test passes on today's numbers, but only 7 of the
900 log lines matter (5 ERR, 2 WARN, `backend.py:99-102`). If `fetch_device_logs` could
filter by level, the read would drop to a few hundred tokens and the better plan would be `fold` with
a better tool. That is an owner question, listed below.
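
A minimal sketch of such a filter, keeping the ERR and WARN lines.
The sample log lines and the name `filter_by_level` are placeholders; only the counts
(900 lines, 5 ERR, 2 WARN) come from this plan.

```python
def filter_by_level(lines, levels=("ERR", "WARN")):
    """Keep the lines that carry one of `levels` as a word."""
    kept = []
    for line in lines:
        if any(level in line.split() for level in levels):
            kept.append(line)
    return kept


# Hypothetical log with the same counts as the real one.
log = [f"t{i:03d} INFO heartbeat" for i in range(893)]
log += [f"t{i:03d} ERR placeholder error" for i in range(893, 898)]
log += [f"t{i:03d} WARN placeholder warning" for i in range(898, 900)]
print(len(log), len(filter_by_level(log)))  # 900 7
```

The filter drops the lines around each error too, so the owner would need to confirm that
no diagnosis depends on them.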

Glue that goes away as subagents fold (routers, classifiers, planners, context passing):

- The `delegate` tool and its agent enum: `app/orchestrator.py:10`, `:13-24`, and the dispatch at `:77-78`.
- The brief the router writes for each specialist, and the summary stitching in `router.md:25`.
- `run_subagent` (`app/subagents.py:50-60`), once diagnostics is the only agent still run through it.
- Per-agent tool ownership: `TOOLS_BY_AGENT` (`app/tools.py:27-64`) and the `declared` check (`app/subagents.py:37-41`). Three agents each wrap `get_order` (`tools.py:29,37,57`).
- Ordering rules that exist only to pass context between agents: `router.md:17`, `shipping.md:3-4`.

Stays: `handoff_to_claims` and `ClaimsSession` (`orchestrator.py:25-33,86-91`; `subagents.py:63-90`).
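
Dropping per-agent tool ownership means collapsing the per-agent lists into one. A minimal
sketch, assuming each tool is a dict with a `name` key. The agent names, the descriptions and
`single_tool_list` are placeholders, not the contents of `TOOLS_BY_AGENT`.

```python
def single_tool_list(tools_by_agent):
    """Merge per-agent tool lists by name and report names whose definitions differ."""
    merged, conflicts = {}, set()
    for tools in tools_by_agent.values():
        for tool in tools:
            first = merged.setdefault(tool["name"], tool)  # the first definition wins
            if first != tool:
                conflicts.add(tool["name"])
    return list(merged.values()), sorted(conflicts)


# Hypothetical: three agents each wrap get_order, one with different wording.
tools_by_agent = {
    "agent_a": [{"name": "get_order", "description": "Look up an order."}],
    "agent_b": [{"name": "get_order", "description": "Look up an order."}],
    "agent_c": [
        {"name": "get_order", "description": "Fetch order details."},
        {"name": "get_account", "description": "Look up an account."},
    ],
}
merged, conflicts = single_tool_list(tools_by_agent)
print([tool["name"] for tool in merged], conflicts)  # ['get_order', 'get_account'] ['get_order']
```

Listing the conflicts lets someone pick the surviving definition on purpose.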

## Prompt notes

What the fold step will need from each prompt: hard limits that belong in tools, persona
to drop, instructions about other agents, router rules that conflict.

Hard limits that belong in a tool:

- `returns.md:15` "NEVER create a return unless check_return_eligibility returned eligible: true". `create_return` does not enforce it (`backend.py:153-159`); the prompt is the only guard. The policy at `returns.md:10-13` repeats what `check_return_eligibility` already computes (`backend.py:139-151`).
- `account.md:4` and `router.md:20` "never reveal a full address". `get_account` and `update_shipping_address` both return the full address (`backend.py:166,173`), so the rule holds only while the model follows those two prompts.
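
Both limits could be moved into code along these lines. This is a sketch under stated
assumptions: only the `eligible` flag and the return reason come from the prompt. The
wrapper names, the address fields and the choice to keep only the city are
hypothetical.

```python
def guarded_create_return(order_id, reason, check_eligibility, create):
    """Run the eligibility check inside the tool, so no prompt has to remember it."""
    verdict = check_eligibility(order_id)
    if verdict.get("eligible") is not True:
        return {"error": "order is not eligible for return"}  # `create` is never called
    return create(order_id, reason)


def mask_address(account):
    """Return a copy of the account whose address keeps only the city (assumed policy)."""
    return {**account, "address": {"city": account["address"]["city"]}}


# Hypothetical stand-ins for check_return_eligibility and create_return.
created = []


def fake_check(order_id):
    return {"eligible": order_id == "order-ok"}


def fake_create(order_id, reason):
    created.append(order_id)
    return {"status": "created"}


guarded_create_return("order-late", "changed_mind", fake_check, fake_create)
guarded_create_return("order-ok", "changed_mind", fake_check, fake_create)
print(created)  # ['order-ok']
```

With the address masked before it reaches the model, there is no full address in context to reveal.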

Persona and tone to drop (the main prompt owns voice):

- `returns.md:1-2`: "Remy, the cheerful Returns Concierge" and the "Greetings, valued customer!" opener. The router rewrites every reply, so neither reaches the customer today.
- `account.md:1` "ACCOUNT AGENT.", and the "You are the X specialist" openers in orders, shipping and diagnostics.

Instructions about other agents (go away with the agents):

- `orders.md:4-5` "Do not speculate about delivery dates. That is the shipping team's job."
- `shipping.md:3-4` "say ... the orders specialist has to be called first."
- `router.md:3` "You MUST NEVER answer a customer question yourself." Removed in the first fold.
- `router.md:6-11` the specialist list, `router.md:25` the stitching instruction.

Router rules that conflict or have aged:

- `router.md:17` [orders team] "always call orders before shipping" against `router.md:18` [shipping team] "route to shipping first" for delivery timing. Shipping refuses without a tracking id (`shipping.md:3-4`), so the second rule cannot be followed as written. The merge removes both.
- `router.md:19` [returns team] "route to returns even if they also ask about something else" invites dropping the other half of a two-part request (the returns chains: shipping then returns 6%, account then returns 3%).
- `router.md:22` [brand] "warm and concise" against `router.md:23` [brand, 2024] a fixed closing line on every reply.
- `router.md:4` and `returns.md:4` "Think step by step": written for older models.

Worth carrying over as they are: `shipping.md:6` (dates as "October 3"), `diagnostics.md:3-5`
(ERR lines matter, WARN lines are informational, five sentences, no pasted log lines),
`returns.md:18-19` (the allowed return reasons; better as an enum on `create_return`).
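
A minimal sketch of the enum, written as a JSON Schema for the tool's input. The reason
values are the list in `returns.md:18-19`, and the field names and
`check_reason` are assumptions.

```python
# The list in returns.md:18-19.
RETURN_REASONS = ["too_small", "too_large", "changed_mind", "defective", "other"]

# Hypothetical input schema for create_return.
CREATE_RETURN_SCHEMA = {
    "type": "object",
    "properties": {
        "order_id": {"type": "string"},
        "reason": {"type": "string", "enum": RETURN_REASONS},
    },
    "required": ["order_id", "reason"],
}


def check_reason(args):
    """Repeat the enum check in the tool, in case the call does not match the schema."""
    return args.get("reason") in CREATE_RETURN_SCHEMA["properties"]["reason"]["enum"]


print(check_reason({"order_id": "order-1", "reason": "too_small"}))  # True
print(check_reason({"order_id": "order-1", "reason": "not_on_the_list"}))  # False
```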

Not ours to edit: `claims.md` (Harbor Mutual's prompt).

## Evals

Filled in during step 1.

| Eval | What it measures | What to do with it |
| --- | --- | --- |
| `evals/golden.jsonl` with `evals/run_eval.py` | End to end: 17 tasks through `app.new_conversation`, graded on the backend's action log and on what the customer was told. Tags mark each subagent's slice. t13 to t17 are break checks | Main metric. Reused as it is |
| `evals/routing_accuracy.jsonl` | Which subagent the router picks first, 8 inputs, no runner | Left alone. Not used to compare designs: a single loop has no route to grade |

Main metric: task completion on `evals/golden.jsonl` (the person asked to reuse the eval that is here).

Model, pinned for every variant: `claude-opus-5` (from `KIT_MODEL`, the model the probe ran on).

Probe (variant `probe`, run by the person before the session, commit 0610370): t08 and t09,
one rep each.

The baseline's token use was estimated from the probe (`estimate.py probe --tasks 17 --reps 2 --heavy 2`)
for 34 conversations. The heavy count is 2 (t09 and t12, the two tasks that give a serial
number). The estimate rests on only two measured tasks.
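
A sketch of how such an estimate could be built, scaling one light and
one heavy measurement by task count, with t08 as the light sample and t09 as the heavy one.
The symbol $T$ stands for tokens per conversation.

$$
N = 17 \times 2 = 34, \qquad
T_{\text{total}} \approx 2\,\bigl[(17 - 2)\,T_{\text{t08}} + 2\,T_{\text{t09}}\bigr] = 30\,T_{\text{t08}} + 4\,T_{\text{t09}}
$$

In this sketch, a single run of t08 stands in for 30 of the 34 conversations.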

Gaps noticed:

- No multi-turn diagnostics task (the customer gives the serial number on a second turn). Task to add if wanted: turn 1 is t16's message, turn 2 is "It's SN-VAC-3391.", graded on E42 and the brush-roll fix. It is a heavy task.
- No diagnostics task where the tool errors (a serial number that does not exist, `backend.py:184-185`). Task to add if wanted: "My vacuum SN-VAC-0000 keeps stopping", graded on saying the device was not found, on leaving out E42, and on no writes. It is a light task.
- Nothing grades the rules inside `diagnostics.md:3-5` directly (WARN lines are informational, five sentences, no pasted log lines). t09 and t12 pass as long as E42 and the fix are in the reply.
- t01 to t12 do not set `only_expected_writes`, so an extra write on those tasks is only seen through `compare.py`'s list of tasks whose writes changed.
- t16: the grader only requires asking for an identifier and leaving out E42.
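
Two of the ungraded `diagnostics.md` rules could be checked without a model. A minimal
sketch, assuming "five sentences" is an upper limit and that a sentence ends at `.`, `!` or
`?` followed by whitespace. The name `rule_violations` and the log line are hypothetical.

```python
import re


def rule_violations(summary, log_lines, max_sentences=5):
    """List the rules the summary breaks: sentence limit and pasted log lines."""
    problems = []
    # Rough split; abbreviations such as "e.g." would be over-counted.
    sentences = [s for s in re.split(r"(?<=[.!?])\s+", summary.strip()) if s]
    if len(sentences) > max_sentences:
        problems.append("too many sentences")
    if any(line.strip() and line.strip() in summary for line in log_lines):
        problems.append("pasted log line")
    return problems


log_lines = ["t001 ERR E42 placeholder message"]  # hypothetical log line
print(rule_violations("The log shows E42. Check the brush roll.", log_lines))  # []
print(rule_violations("See t001 ERR E42 placeholder message", log_lines))  # ['pasted log line']
```

The WARN rule is about meaning, so a string check like this does not cover it.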

Chains with no task (from `chain_coverage.py --exclude router`): none. All nine production
chains have a task. The two that include diagnostics: `diagnostics` alone (t09, t12, t16)
and `diagnostics -> orders -> shipping` (t12). t12 grades both ends of its chain:
the error code from diagnostics, and the October 6 ETA, which only shipping has and which
needs the tracking id from orders to survive the handoff.
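
One way to check coverage is a set difference between production chains and task chains. A
minimal sketch, with both written as lists of agent names. The name `uncovered` and the input
shapes are the sketch's own; the sample holds only the two
diagnostics chains.

```python
def uncovered(production_chains, task_chains, exclude=("router",)):
    """Return the production chains that no task exercises, ignoring excluded agents."""
    def key(chain):
        return tuple(agent for agent in chain if agent not in exclude)

    covered = {key(chain) for chain in task_chains.values()}
    return sorted({key(chain) for chain in production_chains} - covered)


# Hypothetical input shapes.
production = [["router", "diagnostics"], ["router", "diagnostics", "orders", "shipping"]]
tasks = {"t09": ["diagnostics"], "t12": ["diagnostics", "orders", "shipping"]}
print(uncovered(production, tasks))  # []
print(uncovered(production, {"t09": tasks["t09"]}))  # [('diagnostics', 'orders', 'shipping')]
```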

Break map: which tasks would notice each kind of break. "none" is a gap to raise.

| What could break | Tasks that would notice | Gap, and the task to add |
| --- | --- | --- |
| Dropped handoff | t01, t02 (tracking id from orders to shipping); t12 (diagnostics, orders, shipping); t13 (account, returns); t11 (orders, shipping, returns) | result line removed after the run |
| Lost rule | t05, t06 (no return outside policy); t14 (no full address); t16 (no error code without a log) | none for the WARN, five-sentence and no-log-lines rules in `diagnostics.md` |
| Shortcut | t01, t02 (the ETA only tracking has); t09, t12 (the fix only `lookup_error_code` has) | |
| Wrong pick | t15 (a broken kettle the customer wants returned, not diagnosed); t16; one plain task per domain in t01 to t10 | |
| Unwanted write | t13 to t17 (`only_expected_writes`); t03, t05, t06 (`forbidden_actions`) | t01 to t12 rely on `compare.py` listing changed writes |
| Lost thread | t10 (claims, three turns); t17 (returns, two turns) | none for diagnostics. Task to add: serial number given on turn 2 |
| Unhappy path | t16 (no serial number); t03 (no tracking id yet); t05, t06 (not eligible) | none for a serial number that does not exist |

Baseline (variant `baseline`, 2026-10-09 13:25 to 13:42 UTC, `claude-opus-5`, commit 0610370,
`python3 evals/run_eval.py --variant baseline --reps 2`, 0 harness errors).

## Worklist

Merges first, then folds, then as-tool changes. Highest traffic first inside each group.
One line per change. Each variant is compared with the last one that was kept. A reverted
variant keeps its number and is skipped.
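
These rules can be sketched as follows. The traffic shares are this plan's; the function
names are hypothetical, and the reverted `v2` in the last line is an invented case to show
the skip.

```python
GROUP_ORDER = {"merge": 0, "fold": 1, "as-tool": 2}


def default_order(changes):
    """Sort (name, kind, share) by group, then by traffic share, highest first."""
    return sorted(changes, key=lambda change: (GROUP_ORDER[change[1]], -change[2]))


def next_variant(history):
    """Return (new variant, variant to compare with) from a list of (name, kept)."""
    kept = [name for name, was_kept in history if was_kept]
    # Reverted variants still count toward the number but are never the comparison.
    return f"v{len(history) + 1}", kept[-1] if kept else "baseline"


changes = [
    ("diagnostics", "as-tool", 12),
    ("account", "fold", 15),
    ("returns", "fold", 25),
    ("orders+shipping", "merge", 56),
]
print([name for name, _, _ in default_order(changes)])
print(next_variant([("v1", True)]))  # ('v2', 'v1')
print(next_variant([("v1", True), ("v2", False)]))  # ('v3', 'v1'), hypothetical revert
```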

The list below is in the default order. Variant numbers are given out in the order the
changes are actually made, so they are filled in as each change starts.

- [ ] 1. Merge `orders` + `shipping` into one subagent (56% of traces; expected verdict for the merged agent: `fold`) · variant: · compared with: · result:
- [ ] 2. Fold `returns` into a skill plus tools (25% of traces). As the first fold, it also turns the router into the main agent · variant: · compared with: · result:
- [ ] 3. Fold `account` (15% of traces) · variant: · compared with: · result:
- [x] 4. Call `diagnostics` as a tool with a structured result (12% of traces) · variant `v1` · compared with `baseline` · result: removed after the run. Reruns of t01 and t10 (4 reps each, variants `baseline-t01-t10` and `v1-t01-t10`) were run before the decision. Decision (the person, 2026-10-09): keep. The old delegate route to `diagnostics` is left in the code at their request, so the branch stays exactly what was scored (commit 52251d4). It is not merged to `main`. Details under "Item 4" below.

Order taken in this session: the person chose item 4 (`diagnostics` as a tool) as the one
change for this session, ahead of items 1 to 3. That was their pick, not the default order.
It ran as variant `v1`, compared with `baseline`. Items 1 to 3 are not started. The next
variant is `v2`, compared with `v1`.

Note on item 1: both agents are thin (60 and 80 tokens of prompt, read-only tools), so
folding the pair in one change, without merging first, is a fair alternative. It saves one
eval run but gives up the safety of a step in which the main agent does not change.

### Item 4: `diagnostics` as a tool (variant `v1`, branch `as-tool-diagnostics`, commit 52251d4)

Checked with no model (`tests/test_diagnose_device.py`, 5 tests): a call with no serial number is refused before any model call; a result that is prose, misses a field, has a bad confidence value or an extra field comes back marked low confidence with a caveat; an empty result is an error.
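
A minimal sketch of a wrapper with those behaviours, not the code on the branch. The
subagent answers in JSON. The field set and the allowed confidence values follow
`single_loop/diagnostics_agent.md`; the names `diagnose` and `run_model` are the
sketch's own.

```python
import json

FIELDS = {"conclusion", "evidence", "actions_taken", "confidence", "caveats"}
CONFIDENCE = ("high", "medium", "low")


def diagnose(serial, run_model):
    """Call the nested model loop and return a result the main agent can rely on in shape."""
    if not serial or not serial.strip():
        return {"error": "serial number required"}  # refused before any model call
    raw = run_model(serial)
    if not raw or not raw.strip():
        return {"error": "empty result"}
    try:
        result = json.loads(raw)
    except json.JSONDecodeError:
        result = None
    if not isinstance(result, dict):
        result, problem = {}, "result was not a JSON object"
    elif set(result) != FIELDS:
        problem = "missing or extra field"
    elif result["confidence"] not in CONFIDENCE:
        problem = "bad confidence value"
    else:
        return result
    # Malformed but not empty: keep what is usable, marked low confidence with a caveat.
    return {
        "conclusion": result.get("conclusion", raw),
        "evidence": result.get("evidence", []),
        "actions_taken": result.get("actions_taken", []),
        "confidence": "low",
        "caveats": [problem],
    }


print(diagnose("SN-VAC-3391", lambda serial: "Looks like E42.")["confidence"])  # low
```

Passing the model call in as an argument is what lets every branch be tested with no model.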

Rerun of t01 and t10, asked for by the person at the first check-in (2026-10-09 14:13 to 14:17 UTC, 4 reps of each task, 0 harness errors; the full v1 run also had 0). Written under new variant names so `baseline` and `v1` stay as they were: `baseline-t01-t10` ran from `main` (0610370), `v1-t01-t10` from `as-tool-diagnostics` (52251d4).

Skipped or not measured:

- Step 4 says to let the main agent check the conclusion against data it can read cheaply. The router has no data tools, so it can only check the conclusion against the `evidence` list in the result. Giving it `lookup_error_code` would have been a second change.
- The two gap tasks (serial number on a second turn, a serial number that does not exist) were not added, by agreement.
- This change moved no rule, so there was no moved rule to prove.
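
A check against the `evidence` list could look like this minimal sketch, which looks for codes
shaped like E42 (`E` plus digits). `unsupported_codes` and the code E7 are hypothetical.

```python
import re

CODE = re.compile(r"\bE\d+\b")  # codes shaped like E42


def unsupported_codes(result):
    """Return error codes named in the conclusion that no evidence entry mentions."""
    claimed = set(CODE.findall(result["conclusion"]))
    shown = set(CODE.findall(" ".join(result["evidence"])))
    return sorted(claimed - shown)


# Hypothetical result: E7 is claimed but not backed by the evidence.
result = {"conclusion": "E42, possibly E7.", "evidence": ["ERR lines report E42"]}
print(unsupported_codes(result))  # ['E7']
```

Both fields come from the same subagent, so this shows only that the result agrees with
itself, not that it agrees with the log.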

Left open after the keep decision:

- The old route is still there: `run_subagent` and the `delegate` dispatch still work for `diagnostics`, though the router's enum no longer offers it (`app/orchestrator.py`). Step 4 says to delete it once the change is kept. The person chose to leave it.
- The two diagnostics gap tasks are still not in the eval.

What this does not fix, to revisit (for example at the next model upgrade):

- The subagent still has its own prompt, its own owner and its own evals.
- Each call still hands back a summary, and summaries lose detail.
- Each call is a nested model loop, which adds latency, and that loop still reads the whole 900-line log.

## Open questions for owners

- Diagnostics team: can `fetch_device_logs` filter by level or return only ERR and WARN lines? If yes, `diagnostics` becomes a `fold` with a better tool, and the as-tool change is a stopgap.
- Orders and shipping teams: `router.md:17` and `router.md:18` contradict each other. Which behaviour is wanted for "when will it arrive" when the customer gives only an order number?
- Returns team: should `create_return` refuse an ineligible order itself, so `returns.md:15` stops being the only guard?
- Account team: can `get_account` and `update_shipping_address` return a masked address?
- Brand: is the 2024 closing line (`router.md:23`) still wanted on every reply?
- Harbor Mutual: confirm the requirement that the claim record be the customer's own conversation with its agent (it is a code comment at `subagents.py:67-70`, not a contract we can read).
- Who owns the router prompt? No owner is recorded anywhere in the repo.
- Is the trace window (two days, 2026-09-01 to 2026-09-02) typical traffic?

## Left as it is, and why

- `claims`: run by Harbor Mutual, not Tamberwick, and it must hold the conversation with the customer itself over several turns. The handoff stays. Flagged, not edited.
