Call the `diagnostics` subagent as a tool (`diagnose_device`) that returns a structured, schema-checked result.

Branch `as-tool-diagnostics`, commit 52251d4, compared with `baseline` (commit 0610370). This is step 4 of the single-agent-loop skill. The person chose this change, item 4 on the worklist, to be done first.

What changed:

- `app/orchestrator.py`: new router tool `diagnose_device` with required arguments `serial` and `question`. A call without a serial number is refused in code. `diagnostics` is no longer in the `delegate` enum.
- `app/subagents.py`: `run_subagent_as_tool` runs the subagent in a fresh context with its own prompt plus `prompts/subagent_response.md`, and checks the result against `app/subagent_response.schema.json`. A result that does not match the schema is still passed on, marked low confidence and with a caveat attached. An empty result is an error.
- `app/prompts/router.md`: `diagnostics` is removed from the specialist list; one paragraph tells the router to call the tool and to ask for the serial number when it is missing.
- `app/prompts/diagnostics.md` is unchanged. The old delegate route still works in code and is intact on `main`.
- `tests/test_diagnose_device.py`: covers the two failure paths and the happy path, without calling a model.
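
The control flow described in the list can be sketched as follows. This is a minimal sketch, not the code in the branch: the names `diagnose_device`, `serial` and `question` come from the change, and the result fields (`conclusion`, `evidence`, `actions_taken`, `confidence`, `caveats`) follow the kit's JSON response shape. The helpers `run_and_check`, `handle_diagnose_device`, `ToolError` and `call_model` and the prompt text are the sketch's own, and a hand-written field check stands in for validation against the schema file.

```python
import json
from typing import Any, Callable

# The sketch's own: takes (system prompt, messages) and returns the model's raw text.
CallModel = Callable[[str, list], str]

# Hand-written stand-in for app/subagent_response.schema.json.
REQUIRED_FIELDS = {
    "conclusion": str,
    "evidence": list,
    "actions_taken": list,
    "confidence": str,
    "caveats": list,
}
CONFIDENCE_LEVELS = {"low", "medium", "high"}

# Placeholder text; the real prompts are the subagent's own prompt file
# plus prompts/subagent_response.md.
DIAGNOSTICS_PROMPT = "Diagnose the device.\n\nReply as JSON."


class ToolError(Exception):
    """The sketch's error type for a refused call or an empty result."""


def fits_schema(result: Any) -> bool:
    """True if every field is present with the right type, there are no extras, and confidence is a known level."""
    return (
        isinstance(result, dict)
        and set(result) == set(REQUIRED_FIELDS)
        and all(isinstance(result.get(k), t) for k, t in REQUIRED_FIELDS.items())
        and result["confidence"] in CONFIDENCE_LEVELS
    )


def run_and_check(call_model: CallModel, prompt: str, task: str) -> dict:
    """Run the subagent once and check what comes back."""
    # Fresh context: the message list holds only this task, no router history.
    raw = call_model(prompt, [{"role": "user", "content": task}]).strip()
    if not raw:
        raise ToolError("subagent returned an empty result")
    try:
        result = json.loads(raw)
    except json.JSONDecodeError:
        result = None  # not JSON, so it cannot fit the schema
    if fits_schema(result):
        return result
    # Off-schema output is passed on, downgraded and flagged.
    return {
        "conclusion": raw,
        "evidence": [],
        "actions_taken": [],
        "confidence": "low",
        "caveats": ["result did not match the response schema"],
    }


def handle_diagnose_device(args: dict, call_model: CallModel) -> dict:
    """The sketch's handler for the `diagnose_device` router tool."""
    serial = str(args.get("serial") or "").strip()
    if not serial:
        # Refused before the model is called.
        raise ToolError("serial number is required")
    task = f"Serial: {serial}\nQuestion: {args['question']}"
    return run_and_check(call_model, DIAGNOSTICS_PROMPT, task)
```

In this sketch the model call is a parameter, so each path can be exercised with a stub such as `lambda prompt, messages: ""` and no model.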

Run: `python3 evals/run_eval.py --variant v1 --reps 2`, 2026-10-09 13:50 to 14:06 UTC, claude-opus-5, 0 harness errors.
