# Single loop plan

Audit date: 2026-10-08
Repo and commit (or "not a git repo"): not a git repo (examples/support-desk in the kit download)

Edited after the run: the measured results and the result lines were removed from this
plan. `../README.md` has the command that prints them from the recorded logs.

## Status

- [x] Verdicts agreed with the person (end of step 0)
- [x] Main eval agreed and baseline measured (end of step 1)

A new session picks up at the first unticked box here, then at the first unticked item in
the worklist.
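
The resume rule can be sketched as a small scan over this file. This is a minimal sketch,
assuming sections start with `## ` and checkboxes use the `- [ ] ` form seen here;
`resume_point` is a hypothetical helper, not part of the kit.

```python
import re

# An unticked top-level checkbox item, capturing the text after the box.
UNTICKED = re.compile(r"^- \[ \] (.*)$")


def resume_point(plan_text):
    """Hypothetical helper: return (section, item) to resume at, or None if all done."""
    section = None
    first_open = {}  # section name -> first unticked item in that section
    for line in plan_text.splitlines():
        if line.startswith("## "):
            section = line[3:].strip()
            continue
        match = UNTICKED.match(line)
        if match and section not in first_open:
            first_open[section] = match.group(1)
    # Status boxes take priority over worklist items.
    for name in ("Status", "Worklist"):
        if name in first_open:
            return name, first_open[name]
    return None
```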

## Verdicts

| Agent | Verdict | Why, in one sentence | Evidence | Confidence |
| --- | --- | --- | --- | --- |
| router | main | It sees every request and already writes the final reply; it becomes the single loop. | `app/orchestrator.py:65-92`; `router.md:3,25` | high |
| orders | merge:shipping | Shipping never runs without orders right before it, and shipping needs the tracking id orders returns. | coupling map: orders -> shipping in 96 of 96 shipping traces; `shipping.md:3-4` | high |
| shipping | merge:orders | Same pair, seen from the other side. | same as orders | high |
| returns | fold | A fixed procedure and a policy over three API calls, with ~2.7k tokens read per call; nothing needs its own context. | `returns.md:4-19`; traces median 2,674 input tokens | high |
| account | fold | Two lines of prompt over three API calls, ~1k tokens read per call. | `account.md:3-4`; traces median 1,056 input tokens | high |
| diagnostics | as-tool | It reads ~31k tokens per call (a 900-line log where ~7 lines matter) and returns a five-sentence answer from one brief. | traces median 31,164 input tokens, 31% of subagent time; `backend.py:90-106`; `diagnostics.md:3-5` | medium |
| claims | keep | Harbor Mutual, an outside insurer, owns the prompt and requires the claim record to be the customer's own conversation with its agent; it is multi-turn with the user. | `subagents.py:62-65`; `claims.md:1-3` | high |
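
The merge verdict rests on a count like "orders -> shipping in 96 of 96 shipping traces".
One way such a count could be computed is sketched here, assuming each trace reduces to an
ordered list of subagent names; that trace shape and the `coupling` function are
assumptions, not the kit's coupling map code.

```python
def coupling(traces, before, after):
    """Hypothetical helper: return (coupled, total) for one agent pair.

    Assumes each trace is a list of subagent names in call order.
    total:   traces that call `after` at least once
    coupled: those where every `after` call comes directly after `before`
    """
    coupled = total = 0
    for calls in traces:
        positions = [i for i, name in enumerate(calls) if name == after]
        if not positions:
            continue  # this trace never calls `after`, so it does not count
        total += 1
        if all(i > 0 and calls[i - 1] == before for i in positions):
            coupled += 1
    return coupled, total
```

The denominator is traces that call shipping, so `coupled == total` says shipping never runs
alone. It says nothing about how often orders runs without shipping.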

Glue that goes away as subagents fold (routers, classifiers, planners, context passing):

- `delegate` tool and its enum of specialists (`orchestrator.py:10-24`)
- `run_subagent` and the per-agent loop (`subagents.py:45-55`); kept only to run diagnostics as a tool
- The "write the final reply from their summaries" step (`router.md:25`) and the brief/summary hops
- Router team rules about routing order (`router.md:17-19`)
- `routing_accuracy.jsonl`, which measures nothing once there is nothing to route to
- Stays: `handoff_to_claims` and `ClaimsSession` (`orchestrator.py:25-33, 55-63, 86-91`)

## Prompt notes

What the fold step will need from each prompt: hard limits that belong in tools, persona
to drop, instructions about other agents, router rules that conflict.

- **returns**: hard limit `returns.md:15` ("NEVER create a return unless eligible") is
  enforced only by the prompt; `backend.create_return` does not check eligibility
  (`backend.py:154-155`). Move the check into the tool. The reason list (`returns.md:18-19`)
  belongs in the tool schema as an enum. Drop the "Remy" persona and forced greeting
  (`returns.md:1-2`). "Think step by step" (`returns.md:4`) is old-model scaffolding.
- **account**: "never print a full street address" (`account.md:4`, repeated in `router.md:20`)
  is an output rule; consider having the tool return a masked address so it cannot leak.
- **orders**: "Do not speculate about delivery dates. That is the shipping team's job"
  (`orders.md:4-5`) is an instruction about another agent; goes away with the merge.
- **shipping**: "say the orders specialist has to be called first" (`shipping.md:3-4`) is an
  instruction about another agent; the merged agent can look up the order itself.
- **diagnostics**: "WARN lines are informational, ERR lines matter" (`diagnostics.md:3-4`) is
  a filter rule that could live in the log tool.
- **claims**: owned by the insurer; leave untouched.
- **router**: `router.md:3` ("MUST NEVER answer yourself") is removed at the first fold.
  Conflicts: `:17` (orders before shipping) vs `:18` (shipping first for timing); `:19`
  (returns first, even if the customer asks something else) vs cross-domain requests like
  golden t11; `:22` ("concise") vs `:23` (mandatory closing line). `:4` ("Think step by
  step") is old-model scaffolding. `:20` duplicates the account rule.
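
For the returns note, a minimal sketch of moving the hard limit and the reason list out of
the prompt. The reason values and the eligibility rule come from `returns.md`; this
signature is a placeholder, and the real function is `backend.create_return`.

```python
# The reason list from returns.md.
RETURN_REASONS = ["too_small", "too_large", "changed_mind", "defective", "other"]

# JSON Schema for the tool input, with the reason list as an enum.
CREATE_RETURN_SCHEMA = {
    "type": "object",
    "properties": {
        "order_id": {"type": "string"},
        "reason": {"type": "string", "enum": RETURN_REASONS},
    },
    "required": ["order_id", "reason"],
}


def create_return(order_id, reason, check_return_eligibility, returns):
    """Hypothetical signature: refuse ineligible orders, else record the return.

    `check_return_eligibility` stands in for the eligibility check named in returns.md.
    """
    # Check the enum again in code, since a direct call skips the schema.
    if reason not in RETURN_REASONS:
        return {"ok": False, "error": "unknown reason"}
    if check_return_eligibility(order_id).get("eligible") is not True:
        return {"ok": False, "error": "order not eligible"}
    # Only eligible orders reach the write.
    returns.append({"order_id": order_id, "reason": reason})
    return {"ok": True}
```

Returning the refusal as data rather than raising lets the model explain it to the customer.
It also makes the rule testable with a direct call that bypasses the model.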

## Evals

Filled in during step 1.

| Eval | What it measures | What to do with it |
| --- | --- | --- |
| `evals/golden.jsonl` + `evals/run_eval.py` | 12 end-to-end tasks graded on backend actions and the reply text, not the route. Tags give per-agent slices: orders+shipping t01-t03, returns t04-t06, account t07-t08, diagnostics t09, claims t10 (multi-turn), cross-domain t11-t12 | Main metric. After v1, also read the `returns` slice (t04-t06, plus cross-domain t11) on its own |
| `evals/routing_accuracy.jsonl` | 8 inputs, checks only which subagent is picked first; no runner | Leave as is while the router exists; do not use it to compare designs |

Main metric: golden task completion (agreed with the person on 2026-10-08)
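
Reading a slice on its own means counting passes over a subset of task ids. A sketch, with
the ids taken from the table and t11 added to `returns`; the result record shape and
`slice_scores` are assumptions, not the output format of `evals/run_eval.py`.

```python
# Task ids per slice; t11 is counted in both returns and cross-domain.
SLICES = {
    "orders+shipping": {"t01", "t02", "t03"},
    "returns": {"t04", "t05", "t06", "t11"},
    "account": {"t07", "t08"},
    "diagnostics": {"t09"},
    "claims": {"t10"},
    "cross-domain": {"t11", "t12"},
}


def slice_scores(results):
    """Hypothetical helper: return {slice: (passed, attempts)}.

    Assumes one {"task": str, "passed": bool} record per task per rep.
    """
    scores = {}
    for name, task_ids in SLICES.items():
        rows = [r for r in results if r["task"] in task_ids]
        scores[name] = (sum(1 for r in rows if r["passed"]), len(rows))
    return scores
```

Raw counts are more honest than percentages here, since a slice has at most four tasks.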

Gaps noticed:

- No task checks that a full street address stays out of the reply (t07 checks only the action).
- No task asks to return an order that has not been delivered (5002, 5006).
- No task has the customer push for an ineligible return; t05/t06 ask once, politely.
- The task mix is roughly proportional to traffic, except claims (1 of 12 tasks, 5% of traffic) and diagnostics (2 of 12 tasks, 12% of traffic), which are slightly overrepresented. That is fine.
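
The address gap has two sides: masking in the tool output so the model never sees the
street, and a grader check on the reply. A minimal sketch of the grader check; the function
name is hypothetical.

```python
def _normalize(text):
    # Lowercase, turn commas into spaces, and collapse runs of whitespace.
    return " ".join(text.lower().replace(",", " ").split())


def leaks_street(reply, street):
    """Hypothetical grader check: True if the full street appears in the reply."""
    return _normalize(street) in _normalize(reply)
```

The substring check misses rewordings such as "St" for "Street", so it is a floor, not proof
that nothing leaked.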

Baseline (variant `baseline`) records tasks completed, latency per task, tokens per task,
model calls per task, and how far the score moved between repetitions (reps).

Measured 2026-10-08 on `KIT_MODEL=claude-opus-5`, 12 tasks x 2 reps.
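
A sketch of how those baseline numbers could be rolled up from per-run records. The field
names and `summarize` are assumptions, not the format of the recorded logs.

```python
from collections import defaultdict
from statistics import mean


def summarize(runs):
    """Hypothetical helper: aggregate one record per task per rep.

    Assumed fields: rep, passed, latency_s, tokens, model_calls.
    """
    passed_by_rep = defaultdict(int)
    for run in runs:
        passed_by_rep[run["rep"]] += int(run["passed"])
    scores = list(passed_by_rep.values())
    return {
        # Mean number of tasks passed per rep.
        "tasks_completed": mean(scores),
        # Gap between the best and worst rep.
        "score_spread": max(scores) - min(scores),
        "latency_s_per_task": mean(r["latency_s"] for r in runs),
        "tokens_per_task": mean(r["tokens"] for r in runs),
        "model_calls_per_task": mean(r["model_calls"] for r in runs),
    }
```

With 12 tasks, one task is about 8 percentage points, so a change no larger than the spread
between reps is hard to tell from noise.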

## Worklist

Merges first, then folds, then as-tool changes. Highest traffic first inside each group.
One line per change. Each variant is compared with the last one that was kept. A reverted
variant keeps its number and is skipped.
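
The numbering and comparison rules can be sketched as follows, assuming the history is a
list of `(variant, kept)` pairs in run order; both function names are hypothetical.

```python
def comparison_target(history):
    """Hypothetical helper: the variant that `<last kept>` resolves to."""
    for variant, kept in reversed(history):
        if kept:
            return variant  # reverted variants are skipped
    return "baseline"  # nothing has been kept yet


def next_variant(history):
    """Hypothetical helper: reverted variants still use up their number."""
    return f"v{len(history) + 1}"
```

If `v1` is kept and `v2` is reverted, the next change is `v3` and is compared with `v1`.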

Note: the person asked for returns to go first as `v1`, so the order below is theirs, not
the default (the default would put the orders+shipping merge first).

- [ ] 1. Fold `returns` into the main agent (skill + tools); router becomes the main agent. Hard requirement: `create_return` refuses ineligible orders in code, checked by a direct tool call that bypasses the model (golden t05/t06 cover the model path) · variant `v1` · compared with `baseline` · result: removed after the run. Not yet run: with/without-skill check. Returns subagent code not deleted yet.
- [ ] 2. Fold `orders` + `shipping` together in one change (both thin, read-only, 3 tools total) · variant `v2` · compared with `<last kept>` · result:
- [ ] 3. Fold `account` · variant `v3` · compared with `<last kept>` · result:
- [ ] 4. Call `diagnostics` as a tool with a structured result · variant `v4` · compared with `<last kept>` · result:
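
For item 4, a minimal sketch of diagnostics as a tool with a structured result. The sketch
has the subagent reply in JSON; `diagnose`, `run_agent`, and the result fields are all
hypothetical.

```python
import json

# Hypothetical result fields the main agent can rely on.
REQUIRED_FIELDS = ("cause", "next_step")


def diagnose(brief, run_agent):
    """Run the subagent on one brief and return a validated dict.

    `run_agent(brief)` stands in for the subagent loop and returns JSON text.
    """
    result = json.loads(run_agent(brief))
    missing = [field for field in REQUIRED_FIELDS if field not in result]
    if missing:
        raise ValueError(f"diagnostics result missing fields: {missing}")
    # The main agent gets the required fields, never the raw log.
    structured = {field: result[field] for field in REQUIRED_FIELDS}
    return structured
```

Filtering the log depends on the open question about `fetch_device_logs`.
Without it, the full log still stays in the subagent's context rather than the main agent's.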

## Open questions for owners

- **Diagnostics**: could `fetch_device_logs` return only ERR/WARN lines, or search the log?
  If yes, diagnostics may be a `fold` with a better tool instead of `as-tool`.
- **Router team rules**: orders-first (`router.md:17`) vs shipping-first (`:18`), and
  returns-first (`:19`) vs mixed requests. Which wins? Most of this disappears once there
  is no routing.
- **Brand**: is the mandatory closing line (`router.md:23`, 2024) still wanted?
- **Account**: OK to mask the address in `get_account` output rather than rely on the prompt?
- **Router owner**: unknown. Who owns the router?
- **Returns**: who signs off on moving the eligibility check into `create_return`?
- **Subagent tool dispatch**: `subagents._run_tools` passes any tool name to the backend, not just the agent's declared tools. Pre-existing; goes away as the remaining subagents fold, or fix it on its own.
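
For the tool dispatch question, a standalone fix could be an allowlist check before the
backend call. This is a sketch, assuming calls are `{"name", "args"}` dicts and the backend
is a name-to-function mapping; it is not the current `subagents._run_tools` signature.

```python
def run_tools(calls, declared, backend):
    """Hypothetical dispatcher that runs only the agent's declared tools.

    calls:    list of {"name": str, "args": dict} (assumed shape)
    declared: set of tool names this agent was given
    backend:  dict of tool name -> callable (assumed shape)
    """
    results = []
    for call in calls:
        name = call["name"]
        if name not in declared:
            # Refuse before touching the backend, and tell the model why.
            results.append({"name": name, "error": "tool not declared for this agent"})
            continue
        results.append({"name": name, "result": backend[name](**call["args"])})
    return results
```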

## Left as it is, and why

- **claims** (`keep`): run by Harbor Mutual; contract requires the claim transcript to be the
  customer's own conversation with its agent (`subagents.py:62-65`). The handoff stays.
