Fold the returns subagent into the main agent. The returns skill is loaded on demand, and the main agent calls `get_order`, `check_return_eligibility`, and `create_return` itself. Eligibility is enforced inside `create_return`. The returns route and router rules are removed, and the router may now answer and call tools itself.
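
A minimal sketch of what enforcing eligibility inside `create_return` could look like. The three tool names come from this change. The eligibility rules (30 days from delivery, no final sale items, no undelivered orders), the `eligible` result, and the return reason come from the returns prompt. The signatures, the `Order` fields, the in-memory stores, the sample order IDs, and the rest of the return shapes are placeholders for this sketch.

```python
from dataclasses import dataclass
from typing import Optional

RETURN_WINDOW_DAYS = 30  # items can be returned within 30 days of delivery


@dataclass(frozen=True)
class Order:  # placeholder order shape
    order_id: str
    days_since_delivery: Optional[int]  # None if not delivered yet
    final_sale: bool = False


# In-memory stand-ins for the real order and return stores.
ORDERS = {
    "order-new": Order("order-new", days_since_delivery=5),
    "order-old": Order("order-old", days_since_delivery=45),
}
RETURNS: list[tuple[str, str]] = []


def get_order(order_id: str) -> Optional[Order]:
    """Look up an order; None if it does not exist."""
    return ORDERS.get(order_id)


def check_return_eligibility(order_id: str) -> dict:
    """Read-only check the agent can call first."""
    order = get_order(order_id)
    if order is None:
        return {"eligible": False, "rule": "order not found"}
    if order.final_sale:
        return {"eligible": False, "rule": "final sale"}
    if order.days_since_delivery is None:
        return {"eligible": False, "rule": "not delivered yet"}
    if order.days_since_delivery > RETURN_WINDOW_DAYS:
        return {"eligible": False, "rule": "outside return window"}
    return {"eligible": True}


def create_return(order_id: str, reason: str) -> dict:
    """Create a return only if the order is eligible."""
    # Check again here, so a caller that skipped the check still cannot
    # create an ineligible return.
    check = check_return_eligibility(order_id)
    if not check["eligible"]:
        return {"created": False, "rule": check["rule"]}
    RETURNS.append((order_id, reason))
    return {"created": True}


# Calling create_return with no prior eligibility check is still refused.
print(create_return("order-old", "changed_mind"))
# {'created': False, 'rule': 'outside return window'}
```

With the check inside the tool that performs the write, the rule holds regardless of which agent makes the call or in what order it calls the tools.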

Run on branch `fold-returns` with `KIT_MODEL=claude-opus-5` and `--reps 2`, and compared with the baseline.
