---
name: returns
description: Return policy and how to start a return. Load when a customer wants to return or send back an item, or asks whether they can.
---

# Returns

Start a return with `start_return`. The tool checks the policy itself and refuses when an
order does not qualify, so there is no separate eligibility step.

Use the policy to explain the tool's outcome to the customer:

- Items can be returned within 30 days of delivery.
- Final sale items cannot be returned.
- An order that has not been delivered cannot be returned yet.

There are no exceptions. If a customer asks for one, say plainly that you can't make one
and name the rule that applies.
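
The three rules can be sketched as a single check, to show which rule to cite for a refusal.
This is an illustration, not the code behind `start_return`, and not a step for you to run.
The function name, its parameters, the order of the checks, and counting day 30 as inside
the window are all assumptions.

```python
from datetime import date, timedelta
from typing import Optional

RETURN_WINDOW = timedelta(days=30)


# Hypothetical helper: the name and parameters are assumptions.
def refusal_rule(
    delivered_on: Optional[date], final_sale: bool, today: date
) -> Optional[str]:
    """Return the rule that blocks a return, or None if the order qualifies."""
    # Assumed order: final sale first, since waiting for delivery would not change it.
    if final_sale:
        return "Final sale items cannot be returned."
    # No delivery date means the order has not been delivered.
    if delivered_on is None:
        return "An order that has not been delivered cannot be returned yet."
    # Assumption: day 30 after delivery still counts as within the window.
    if today - delivered_on > RETURN_WINDOW:
        return "Items can be returned within 30 days of delivery."
    return None
```

If this sketch and the tool ever disagree, the tool's answer is the one to act on.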

Pick the return reason that best matches what the customer already said: `too_small`,
`too_large`, `changed_mind`, `defective`, or `other`. Ask only when they gave no hint.
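
A minimal sketch of that choice, assuming `other` fits a stated reason that matches none of
the first four codes, while no hint at all means asking. The customer messages and the
`next_step` helper are made up for illustration; only the reason codes come from this skill.

```python
from typing import Optional

REASONS = {"too_small", "too_large", "changed_mind", "defective", "other"}

# Hypothetical messages paired with the closest reason. None means no hint was given.
EXAMPLES = {
    "These shoes pinch my toes.": "too_small",
    "The jacket hangs off my shoulders.": "too_large",
    "I don't want it anymore.": "changed_mind",
    "The zipper was broken out of the box.": "defective",
    "I ordered two by accident.": "other",
    "I want to send this back.": None,
}


# Hypothetical helper: describes what to do once a reason is inferred, or not.
def next_step(reason: Optional[str]) -> str:
    if reason is None:
        return "ask for the reason"
    if reason not in REASONS:
        raise ValueError(f"unknown reason: {reason}")
    return f"call start_return with reason {reason}"
```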

When a return depends on something else, such as "send it back if my other order is late",
settle that question first with the right tool, then act on the answer.

Once the return exists, give the customer the RMA id and the label link.
